Get the developer newsletter

Product updates, how-tos, community spotlights, and more. Delivered monthly to your inbox.

Please provide your email address if you'd like to receive our monthly developer newsletter. By submitting, you acknowledge the Anthropic Privacy Policy. You can unsubscribe at any time.